Collaborate with Claude across Microsoft 365 apps
This lesson's video contains no spoken narration (screen demonstration with background audio only).
Key takeaways
- Claude lives inside the document. Claude shows up as an add-in inside Word, Excel, PowerPoint, and Outlook, working on the files and spaces you have open.
- One conversation can carry context across the apps. Build the analysis in Excel and hand it to PowerPoint to make the slide. Use the Word memo as the source for the draft Outlook reply.
- Claude in Cowork and Claude in Microsoft 365 (M365) are different tools for different moments. Claude in Cowork builds finished deliverables from many sources. Claude in M365 is for refining, debugging, and shaping a file you're already working on, and for carrying context from that file into the other documents you're building.
What Claude does inside each app
Excel. Analyze data, write formulas, debug #REF! errors and circular references, run scenario tests without breaking the model, build a sheet from a template, cite back to specific cells. The strongest move: "Pull the actuals from the Q3 sheet, compare them to the Q3 plan in the same workbook, and write the variance commentary in column F next to each line item."
PowerPoint. Read your slide master, fonts, and color scheme, then build slides that match. Generate native, editable charts (not pasted images). Operate on whatever slide you have selected. The strongest move: "Take the analysis I just did in Excel and turn it into a three-slide deck for the QBR, using our deck template."
Word. Draft, revise, and reformat in place. Work with comments and tracked changes. Pull context from connected sources to ground the draft. The strongest move: "Draft the executive summary based on the body of this memo and the source data referenced in the appendix."
Outlook. Triage incoming mail with context from the rest of your work. Draft replies that reflect prior threads, calendar context, and recent decisions.
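It helps to know what the Excel variance prompt above is asking for, so you can check the commentary you get back. Here is a minimal sketch of the actual-versus-plan arithmetic, not a description of how Claude computes it. The function name variance_comment, the 5% threshold, the comment wording, and the sample rows are all assumptions made up for illustration.

```python
def variance_comment(item: str, actual: float, plan: float,
                     threshold: float = 0.05) -> str:
    """Hypothetical helper: one line of commentary for one line item."""
    if plan == 0:
        # Percent variance is undefined here (Excel would show #DIV/0!).
        return f"{item}: no plan value; actual is {actual:,.0f}."
    delta = actual - plan
    pct = delta / abs(plan)
    if abs(pct) < threshold:  # Assumed 5% cutoff for "in line with plan".
        return f"{item}: in line with plan ({pct:+.1%})."
    direction = "above" if delta > 0 else "below"
    return f"{item}: {abs(delta):,.0f} {direction} plan ({pct:+.1%})."


# Placeholder rows of (line item, Q3 actual, Q3 plan); not real data.
rows = [("Revenue", 1080, 1000), ("Travel", 98, 100), ("Software", 45, 60)]
for item, actual, plan in rows:
    print(variance_comment(item, actual, plan))
# Revenue: 80 above plan (+8.0%).
# Travel: in line with plan (-2.0%).
# Software: 15 below plan (-25.0%).
```

The sketch says "above" and "below" rather than "favorable" and "unfavorable" because the sign means different things for revenue and for costs. If your team has a convention for that, or its own threshold, it's worth stating in the prompt.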
Move work across the apps in one conversation
The cross-app move is where Claude in M365 starts to feel different from working in any single app. Instead of starting each document from scratch, you carry the context of one into the next.
- Outlook → Word. A client brief lands in your inbox. "Open the brief in Word and start the memo from our firm template." Word launches with the attachment open and the email thread already loaded in the sidebar. Claude already knows what the sender asked for.
- Word → Excel. Partway through the memo you need the numbers behind it. "Build the market-sizing model behind option 2." Excel opens, and Claude pulls the assumptions from the brief it just read in Word and builds a multi-tab model with formulas you can inspect.
- Excel → PowerPoint. "Turn this into the steering-committee deck in the client template." Claude builds the deck on your slide master, with native, editable charts that use the updated numbers from Excel.
- Back to Outlook. "Find 30 minutes with the team before Thursday." Claude drafts the invite with the attendees filled in and waits for you to click Send.
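The last step above, finding 30 minutes with the team, comes down to looking for a gap across everyone's busy time. Here is a minimal sketch of that search, assuming the attendees' busy blocks are already collected in one list and cover a single working window. It illustrates the request rather than how Claude or Outlook schedules meetings; the function name first_free_slot, the date, and the calendar entries are hypothetical.

```python
from datetime import datetime, timedelta
from typing import Optional


def first_free_slot(
    busy: list[tuple[datetime, datetime]],
    window_start: datetime,
    window_end: datetime,
    length: timedelta = timedelta(minutes=30),
) -> Optional[datetime]:
    """Hypothetical helper: earliest start when nobody is busy, or None."""
    cursor = window_start  # Earliest candidate start time so far.
    for busy_start, busy_end in sorted(busy):
        if busy_start - cursor >= length:
            break  # The gap before this block is long enough.
        # Move past this block; max() handles overlapping meetings.
        cursor = max(cursor, busy_end)
    # The meeting must also end before the window closes.
    return cursor if window_end - cursor >= length else None


def at(hour: int, minute: int = 0) -> datetime:
    """Hypothetical shorthand for a time on one placeholder date."""
    return datetime(2025, 1, 8, hour, minute)


# Placeholder busy blocks pooled from all attendees; not real data.
busy = [(at(9), at(10)), (at(9, 30), at(10, 15)), (at(10, 30), at(11))]
slot = first_free_slot(busy, at(9), at(12))
print(slot.strftime("%H:%M") if slot else "no slot")  # prints 11:00
```

The 15-minute gap at 10:15 is too short, so the search moves on to 11:00. The sketch ignores time zones and tentative holds, which are worth checking before you click Send.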
When to use M365 versus Cowork
A useful rule:
- Reach for Cowork when the work pulls from many sources and ends in a deliverable: building the brief from twenty source files, pulling a report together from your CRM and three Slack channels, running a workflow on a schedule.
- Reach for Claude inside M365 when you're working in the Office files themselves: editing in place and carrying context from one app to the next.
Most real work uses both. Claude in Cowork builds the first draft of the deck; you open it in PowerPoint and refine it with Claude slide by slide. Claude in Cowork pulls the data into the model; you open it in Excel and ask Claude to investigate the outlier you spotted. The two surfaces hand off cleanly because it's the same file in both.
Try it now
First, install the Claude add-in for the Microsoft 365 app you use most. See Work across Excel, PowerPoint, and Word for setup and plan availability. Claude for Outlook has its own listing; see Claude for Outlook for setup. If your IT team manages add-ins, check with them.
Then open one of the M365 apps with a real document you're working on this week. Try one move with Claude inside the app: refine a paragraph, debug a formula, or build a slide from a passage in a Word doc. The first time you see Claude edit the document in front of you, the difference from chat-then-paste is clear.
What’s next
You've now seen Claude at work on the desktop, in the browser, and inside the documents themselves. Module 4 turns to the parts of using Cowork that matter once you're handing it real work: working safely, making sure the things you build behave, and sharing them with your team.