In this lesson

By the end, you’ll be able to:
  • Recognize the kinds of work Claude in Chrome unlocks
  • Use Chrome alongside Cowork on a real piece of work

Watch it work

Claude in Chrome brings AI where you're already working

The video shows how Claude can work in Chrome to read, click, and navigate websites alongside you.

Key takeaways

  • Claude in Chrome is the bridge for tools that don't have a connector. If a tool lives in a browser, Claude can read its pages and act on them.
  • Claude in Chrome and Cowork work together. Claude gathers information and takes actions in the browser, then uses the results to build the deliverable back in Cowork. One conversation, both surfaces.
  • You stay in control. By default, Claude in Chrome asks before sensitive actions, and you can approve or deny each one.

What this unlocks

A few examples that matter in real work:

  • Internal dashboards. Your finance team's Tableau view, your sales ops Looker dashboard, the BI tool with the metric you check every Monday. Claude can pull the numbers, download them to your computer, and use that context for Cowork tasks.
  • Vendor portals and customer systems. The procurement portal that doesn't have an API. The CRM that's behind your single sign-on. The customer support tool where every ticket has to be triaged. Claude can navigate the portal, pull what you need, and act on it the way you would.
  • Web apps behind a login. Anything with a browser interface, even a tool your team built, becomes scriptable with a plain-language request: "Open the procurement system, find every PO from our top ten suppliers in Q3, and pull the line items into a spreadsheet."
  • Web research that ends in a deliverable. Open ten tabs, pull what's on each, and turn it into a brief, with no copy-paste.

The pattern: any time you'd find yourself thinking "I'd love to give this context to Claude, but it lives on the web," Claude in Chrome is the answer.
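
To see how much work the procurement prompt delegates, here is a minimal sketch of the same logic once the line items have been read off the page. It is an illustration, not what Claude runs. The sample rows, field names, and function names are all hypothetical, and the sketch assumes that "top" means highest Q3 spend and that Q3 means calendar July through September.

```python
import csv
import io
from collections import defaultdict
from datetime import date

# Hypothetical line items standing in for what was read from the portal.
LINE_ITEMS = [
    {"po": "PO-1", "supplier": "Supplier A", "date": date(2025, 7, 9), "item": "Laptops", "amount": 9000},
    {"po": "PO-2", "supplier": "Supplier B", "date": date(2025, 8, 21), "item": "Monitors", "amount": 1200},
    {"po": "PO-3", "supplier": "Supplier C", "date": date(2025, 9, 2), "item": "Cables", "amount": 300},
    {"po": "PO-4", "supplier": "Supplier A", "date": date(2025, 10, 6), "item": "Docks", "amount": 5000},
]


def top_supplier_items(rows, year, n=10):
    """Return Q3 line items from the n suppliers with the highest Q3 spend."""
    # Assumption: Q3 is the calendar quarter (July to September).
    q3 = [r for r in rows if r["date"].year == year and 7 <= r["date"].month <= 9]
    spend = defaultdict(int)
    for r in q3:
        spend[r["supplier"]] += r["amount"]
    # Assumption: "top" suppliers are ranked by total spend within the quarter.
    top = set(sorted(spend, key=spend.get, reverse=True)[:n])
    return [r for r in q3 if r["supplier"] in top]


def to_csv(rows):
    """Render the rows as CSV text that a spreadsheet app can open."""
    buffer = io.StringIO()
    fields = ["po", "supplier", "date", "item", "amount"]
    writer = csv.DictWriter(buffer, fieldnames=fields, lineterminator="\n")
    writer.writeheader()
    writer.writerows(rows)
    return buffer.getvalue()


# n=2 keeps the sample small; the prompt asks for ten.
selected = top_supplier_items(LINE_ITEMS, year=2025, n=2)
print(to_csv(selected))
```

The two assumptions in the comments are the same choices Claude would have to make. If your company ranks suppliers differently or uses a fiscal calendar, say so in the prompt.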

Use it with Cowork

A real example: your team's customer health dashboard lives behind a login and doesn't have a connector. You want a one-page summary of every account showing yellow or red, by Friday.

In Cowork, you say:

Open the customer health dashboard in Chrome, pull every account showing yellow or red, and for each one, pull the past 30 days of activity from the customer's folder in Drive and recent threads in #customer-success in Slack. Build a one-page summary I can review before my Friday call.

Claude hands the browser steps to Claude in Chrome, takes the data back, pulls the supporting context from Drive and Slack, and builds the summary in your folder. One delegation, three sources of context.
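
The shape of that delegation (filter the dashboard, look up each account in two other sources, assemble one page) can be sketched in a few lines. This is a rough model of the data flow, not Claude's implementation. The accounts, dates, notes, and the build_summary function are hypothetical, and listing red accounts before yellow is an assumed ordering.

```python
from datetime import date, timedelta

# Hypothetical data standing in for the three sources of context.
DASHBOARD = [("Account A", "yellow"), ("Account B", "green"), ("Account C", "red")]
DRIVE = {
    "Account C": [
        (date(2025, 3, 10), "Renewal notes updated"),
        (date(2025, 1, 5), "Kickoff deck added"),
    ],
}
SLACK = {"Account A": ["Onboarding question"], "Account C": ["Escalation thread"]}


def build_summary(dashboard, drive, slack, today):
    """Summarize yellow and red accounts with recent Drive and Slack context."""
    cutoff = today - timedelta(days=30)
    rank = {"red": 0, "yellow": 1}  # Assumption: red accounts are listed first.
    at_risk = sorted(
        (row for row in dashboard if row[1] in rank), key=lambda row: rank[row[1]]
    )
    lines = []
    for name, status in at_risk:
        # Keep only Drive activity from the past 30 days.
        recent = [note for day, note in drive.get(name, []) if cutoff <= day <= today]
        threads = slack.get(name, [])
        lines.append(f"{name} ({status})")
        lines.append("  Drive: " + ("; ".join(recent) or "no activity in the past 30 days"))
        lines.append("  Slack: " + ("; ".join(threads) or "no recent threads"))
    return "\n".join(lines)


summary = build_summary(DASHBOARD, DRIVE, SLACK, today=date(2025, 3, 14))
print(summary)
```

The dashboard decides which accounts appear; Drive and Slack only add context. An at-risk account with nothing in Drive still shows up, with the gap stated explicitly.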

A few watch-outs

  • You need to be signed in. Claude can't sign in to a tool for you. If the dashboard requires authentication, you log in once in your browser; Claude works in the session you're already authenticated in.
  • Be deliberate about what you give Claude access to on the web. As with connectors, Claude sees what you see, but in the browser that includes anything you have access to. For sensitive sites, narrow what Claude can act on, and review each action before approving it.
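
One way to think about these watch-outs is as three checks in a row: is the site in scope, are you signed in, and did you approve the action? The sketch below is a mental model only, not how Claude in Chrome is built or configured. The hosts, the list of sensitive action kinds, and the decide function are hypothetical, and it assumes every in-scope site requires a login.

```python
from dataclasses import dataclass
from urllib.parse import urlparse

# Hypothetical scope: the sites you have chosen to let Claude act on.
ALLOWED_HOSTS = {"health.example.com", "procurement.example.com"}
# Assumption: these action kinds count as sensitive in this sketch.
SENSITIVE_KINDS = {"submit", "delete", "purchase"}


@dataclass(frozen=True)
class Action:
    kind: str
    url: str


def decide(action, signed_in_hosts, approve):
    """Return the outcome for one proposed browser action.

    approve is a callback standing in for you: it returns True or False.
    """
    host = urlparse(action.url).hostname
    if host not in ALLOWED_HOSTS:
        return "blocked: site out of scope"
    if host not in signed_in_hosts:  # Assumption: every allowed site needs a login.
        return "paused: sign in first"
    if action.kind in SENSITIVE_KINDS and not approve(action):
        return "denied"
    return "allowed"


signed_in = {"health.example.com"}
for action in [
    Action("read", "https://health.example.com/accounts"),
    Action("delete", "https://health.example.com/accounts/7"),
    Action("read", "https://procurement.example.com/pos"),
]:
    # Here every approval request is denied.
    print(action.kind, action.url, "->", decide(action, signed_in, lambda a: False))
```

In this model, narrowing the scope comes first, so an out-of-scope site never reaches the approval step at all.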

For the latest setup guidance, see Get started with Claude in Chrome.

Try it now

Pick one task on your plate that lives in a browser-based tool with no connector. Open Cowork, describe the task, and let Claude do the browser steps in Chrome and bring the results back to Cowork.

What’s next

In the next lesson, you'll see Claude at work inside the M365 apps where a lot of work actually lands: Word, Excel, PowerPoint, and Outlook.