Skills: Teach Claude Cowork your way

Lesson 7 (10 min)

In this lesson

By the end, you’ll be able to:
  • Define a skill and explain how Claude uses one
  • Recognize the four building blocks a skill can include
  • Build a skill from one of your own recurring processes

What a skill actually is

A skill is a reusable playbook: a folder of files and resources that teaches Claude how to do a specific kind of work the way you'd want it done. When you start a task that matches the skill, Claude loads the playbook and follows it.

Skills kick in right when a task needs them. You don't have to invoke them by name; Claude notices when a task matches a skill you have installed and loads it automatically. You can also be explicit ("use the board memo drafting skill") when you want to.

What’s inside a skill

A skill is more than a long instruction. It can include four kinds of files, and together they let you encode a real process well enough that Claude can run it the way your team would:

  • Instructions (the SKILL.md file). The brief that tells Claude what the skill does, when to use it, and how to do it. Write it the way you'd write a runbook for a new colleague: specific enough that they can do the work without coming back to ask.
  • Assets. Logos, brand templates, slide masters, fonts. The raw materials the skill uses to produce real-looking output.
  • References. Examples of good output, style guides, clause libraries, the past work you'd hand a new teammate as the bar to match. References are how Claude learns what "good" looks like for this kind of work.
  • Scripts. Small pieces of code Claude can run for the parts of the process that should happen the same way every time, such as a variance calculation, a structured comparison, a chart formatter, or a doc reformatter.
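
To make the scripts idea concrete, here is a minimal sketch of what a variance calculation script might look like. The function name variance_report, the 10% threshold, and the sample figures are all hypothetical; your own skill would use your team's definitions.

```python
# Hypothetical skill script: the names, threshold, and figures are assumptions.
def variance_report(budget, actual, threshold_pct=10.0):
    """Compare actual to budget per line item and flag large swings."""
    rows = []
    # Cover every item that appears in either input, in first-seen order.
    for item in dict.fromkeys([*budget, *actual]):
        planned = budget.get(item, 0)
        spent = actual.get(item, 0)
        diff = spent - planned
        if planned == 0:
            # A percentage is undefined with no budget, so flag any nonzero amount.
            pct, flagged = None, diff != 0
        else:
            pct = diff * 100 / planned
            flagged = abs(pct) >= threshold_pct
        rows.append({"item": item, "diff": diff, "pct": pct, "flagged": flagged})
    return rows


if __name__ == "__main__":
    # Made-up figures, for illustration only.
    budget = {"travel": 10_000, "software": 4_000}
    actual = {"travel": 12_500, "software": 3_900}
    for row in variance_report(budget, actual):
        print(row["item"], row["diff"], row["pct"], row["flagged"])
    # travel 2500 25.0 True
    # software -100 -2.5 False
```

Putting the arithmetic in a script means the threshold and the edge cases are handled identically on every run, while the instructions cover the judgment calls, like how to explain a flagged line.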

A skill can use any combination of these. Some skills are just a SKILL.md file with instructions, and for some processes that's all you need. Others add a folder of brand assets. Others use all four. The mix follows the work: include what the process needs and nothing more.
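
One way to picture the mix is to lay out two skill folders side by side: one with instructions only, one with all four parts. This is a rough sketch, assuming subfolders named assets, references, and scripts and a SKILL.md that opens with a short name and description header. The helper scaffold_skill and both example skills are hypothetical, so check the current skill format before relying on this layout.

```python
import tempfile
from pathlib import Path

# Assumption: the optional parts live in subfolders with these names.
OPTIONAL_PARTS = ("assets", "references", "scripts")

# Assumption: SKILL.md opens with a name/description header, then the steps.
SKILL_TEMPLATE = """---
name: {name}
description: {description}
---

{steps}
"""


def scaffold_skill(root, name, description, steps, parts=()):
    """Hypothetical helper: write SKILL.md plus only the requested subfolders."""
    unknown = set(parts) - set(OPTIONAL_PARTS)
    if unknown:
        raise ValueError(f"unknown parts: {sorted(unknown)}")
    skill_dir = Path(root) / name
    skill_dir.mkdir(parents=True)
    # Number the steps like a runbook.
    numbered = "\n".join(f"{i}. {step}" for i, step in enumerate(steps, start=1))
    text = SKILL_TEMPLATE.format(name=name, description=description, steps=numbered)
    (skill_dir / "SKILL.md").write_text(text, encoding="utf-8")
    for part in parts:
        (skill_dir / part).mkdir(exist_ok=True)
    return skill_dir


if __name__ == "__main__":
    with tempfile.TemporaryDirectory() as tmp:
        # Instructions only.
        small = scaffold_skill(
            tmp, "weekly-update", "Use when drafting the weekly team update.",
            ["List wins.", "List risks."],
        )
        # All four building blocks.
        full = scaffold_skill(
            tmp, "board-memo", "Use when drafting a board memo.",
            ["Pull the numbers.", "Draft in the template."], parts=OPTIONAL_PARTS,
        )
        print(sorted(p.name for p in small.iterdir()))  # ['SKILL.md']
        print(sorted(p.name for p in full.iterdir()))
        # ['SKILL.md', 'assets', 'references', 'scripts']
```

In this sketch SKILL.md is always written and everything else is opt-in, so a folder only grows when the work calls for it.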

This combination of building blocks is what makes skills so useful for codifying how your team works. Cowork is a coworker that can act on your behalf, and skills are how you get it to do the work the way it should be done. The instructions tell it what to do; the assets give it the raw materials; the references show it what good looks like; the scripts let it run the repeatable parts the same way every time.

Build a skill with Claude

The fastest way to build a skill is with Claude.

Start a new conversation (select Cowork if you see the option) and say something like:

I want to build a skill for [the recurring process you're tired of re-explaining]. Walk me through what you need to know.

Claude will ask a few questions: what the skill should do, when it should trigger, what good output looks like, and what resources it should draw on. Answer as specifically as you can, and point to real examples of the work, real templates, and real prior outputs. The result is a skill folder, ready to install, with the SKILL.md and any assets, references, and scripts the skill needs.
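
If you'd like a quick look at that folder before installing it, one simple check is whether every file the instructions mention is actually there. This is a minimal sketch, assuming the instructions refer to files by relative paths under assets/, references/, or scripts/. The function review_skill and the sample file names are hypothetical, and this is not an official validator.

```python
import re
import tempfile
from pathlib import Path

# Assumption: SKILL.md mentions supporting files by relative paths like these.
PATH_PATTERN = re.compile(r"\b(?:assets|references|scripts)/[\w./-]+")


def review_skill(skill_dir):
    """Hypothetical check: return a list of problems found in a skill folder."""
    skill_dir = Path(skill_dir)
    skill_md = skill_dir / "SKILL.md"
    if not skill_md.is_file():
        return ["SKILL.md is missing"]
    text = skill_md.read_text(encoding="utf-8")
    # Strip sentence-ending periods that the pattern picks up.
    mentions = {m.rstrip(".") for m in PATH_PATTERN.findall(text)}
    return [
        f"SKILL.md mentions {mention}, but it is not in the folder"
        for mention in sorted(mentions)
        if not (skill_dir / mention).exists()
    ]


if __name__ == "__main__":
    with tempfile.TemporaryDirectory() as tmp:
        folder = Path(tmp)
        # Made-up skill: the script exists, the reference memo does not.
        (folder / "scripts").mkdir()
        (folder / "scripts" / "variance.py").write_text("", encoding="utf-8")
        (folder / "SKILL.md").write_text(
            "Run scripts/variance.py, then match references/q3-memo.md.\n",
            encoding="utf-8",
        )
        for problem in review_skill(folder):
            print(problem)
        # SKILL.md mentions references/q3-memo.md, but it is not in the folder
```

An empty list only means the mentioned files exist. Reading the SKILL.md yourself is still the way to judge whether the steps match your process.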

Once the skill is installed, you'll find it among your skills. To change it, give Claude the correction and ask it to update the skill. For example: "Add a step that flags any deal over $100K that slipped two stages. That always matters." Claude updates the skill, and you save it to keep the change.
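
A rule like that one is a good fit for a script, since it should run the same way every time. Here is one sketch of how it could be written, assuming "slipped two stages" means a deal moved backward two or more positions in the pipeline. The stage names, field names, function flag_slipped_deals, and sample deals are hypothetical; Claude's actual update could look different.

```python
# Assumption: hypothetical pipeline stages, ordered earliest to latest.
STAGES = ["prospect", "qualified", "proposal", "negotiation", "closed"]
RANK = {stage: i for i, stage in enumerate(STAGES)}


def flag_slipped_deals(deals, min_amount=100_000, min_slip=2):
    """Hypothetical rule: return names of large deals that moved backward."""
    flagged = []
    for deal in deals:
        # Positive when the current stage is earlier than the previous one.
        slip = RANK[deal["previous_stage"]] - RANK[deal["current_stage"]]
        # "Over $100K" is read as strictly greater than the threshold.
        if deal["amount"] > min_amount and slip >= min_slip:
            flagged.append(deal["name"])
    return flagged


if __name__ == "__main__":
    # Made-up deals, for illustration only.
    deals = [
        {"name": "Deal A", "amount": 150_000,
         "previous_stage": "negotiation", "current_stage": "qualified"},
        {"name": "Deal B", "amount": 250_000,
         "previous_stage": "proposal", "current_stage": "qualified"},
        {"name": "Deal C", "amount": 80_000,
         "previous_stage": "negotiation", "current_stage": "prospect"},
    ]
    print(flag_slipped_deals(deals))  # ['Deal A']
```

Deal B slipped only one stage and Deal C is under the threshold, so neither is flagged. Details like these (over versus at least, exactly two stages versus two or more) are worth spelling out when you ask for the update.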

Skills work the same way in any conversation, including conversations inside a project. A skill you build for variance analysis will load whenever variance analysis is the task, whether you're working in your default Cowork session or in a specific finance project.

Lesson reflection

Think of one process you repeat: a report you run, a format you always use, a checklist you follow. Jot it down. That's your first skill candidate. You don't need to build it now; come back and build it with Claude when you have time.

What’s next

Skills package your specific workflows so anyone on your team can run them and get the same quality result. Plugins bundle several skills and connectors into one installable package built around a job. That's the next lesson.