In this lesson

By the end, you’ll be able to
  • Give Claude a place to work: a folder on your computer in the desktop app, or a project
  • Connect the apps where your work lives
  • Recognize which actions Claude asks about first, and which it doesn't, so you can hand off work with confidence

Get set up

You can use Cowork in the Claude desktop app, on the web, or in the Claude mobile app. This lesson uses the desktop app, because that is where Claude can work directly with files on your computer. If you don't have it yet, install it from claude.com/download, open it, and sign in; you'll need a paid Claude plan. The Help Center's “Get started with Claude Cowork” article walks through setup step by step.

Pointing Claude at a folder

From the message box, add a folder on your computer. This is the single most important setup choice you'll make for each new task, because the folder is where the work lives. Claude reads every file inside (Word docs, Excel files, PDFs, PowerPoints, whatever's there) and saves finished outputs back to the same location.

Choose a folder that's scoped to one project or stream of work. Claude doesn't need access to your entire documents folder, just the one that holds the files the task needs.

The folder is where Cowork has read AND write access. It can open your files, edit them, create new ones, and organize them. That's what makes a working folder different from attaching files to a message: Claude reads what's there and also saves finished work back to the same place.

Pick a real folder with the right context. Cowork works best when the folder already holds what the task depends on: the source materials, the relevant documents, the templates.
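
If you're comfortable running a short script, you can check a folder's scope before you hand it over. The sketch below counts files by type, so you can see roughly what Claude would have to work with. It isn't part of Cowork: the function name and demo file names are made up for illustration, and counting subfolders too is an assumption about what you'd want to see.

```python
import tempfile
from collections import Counter
from pathlib import Path


def summarize_folder(folder: Path) -> Counter:
    """Hypothetical helper: count the files under a folder by extension."""
    return Counter(
        path.suffix.lower() or "(none)"  # files with no extension get their own bucket
        for path in folder.rglob("*")    # assumption: include subfolders
        if path.is_file()
    )


# Demo on a throwaway folder with made-up file names.
with tempfile.TemporaryDirectory() as tmp:
    for name in ("brief.docx", "budget.xlsx", "notes.docx"):
        (Path(tmp) / name).touch()
    print(sorted(summarize_folder(Path(tmp)).items()))
    # prints [('.docx', 2), ('.xlsx', 1)]
```

Hundreds of files, or types that have nothing to do with the task, suggest the folder is scoped too broadly.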

Cloud-based files behave differently, and what Claude can do with them depends on the connector. Some connectors are read-and-search only. Others can also act on files: Google Drive can create, share, move, and trash files, and Microsoft 365 (M365) can create and update files when its write tools are on for your account. To confirm what a connector can do, check its description when you enable it.

Your working folder is where Claude edits your files directly, so that's where documents get built and revised. When the files live on your computer, start the task from the desktop app; a task started from the web or your phone can reach your connectors but not your local folders.
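
One way to keep the desktop, web, and mobile difference straight is to write it down as a rule. This is a minimal sketch of that rule, not Cowork's own code; every name in it is made up, and it assumes you've added a local folder whenever you start from the desktop app.

```python
from enum import Enum


class Surface(Enum):
    """Hypothetical: where the task was started."""
    DESKTOP = "desktop app"
    WEB = "web"
    MOBILE = "mobile app"


def reachable_sources(surface: Surface, enabled_connectors: set) -> set:
    """Hypothetical helper: what a task started on this surface can reach."""
    sources = set(enabled_connectors)  # connectors are reachable from every surface
    if surface is Surface.DESKTOP:
        sources.add("local folder")    # assumption: a folder was added to the task
    return sources


for surface in Surface:
    print(surface.value, sorted(reachable_sources(surface, {"Google Drive"})))
# desktop app ['Google Drive', 'local folder']
# web ['Google Drive']
# mobile app ['Google Drive']
```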

Adding connectors

Connectors are how Claude reaches into the apps where your work already happens: your email, your calendar, your team messaging tool, your CRM, your cloud storage. You set them up once, then toggle them on or off for each task from the + menu in the message box.

Connectors most people set up first:

  • Email and calendar (Outlook via M365 or Gmail) — for pulling context out of meetings, drafting follow-ups, finding past threads
  • Messaging (Slack or Teams via M365) — for searching channel history and synthesizing what your team has said
  • Cloud storage (SharePoint or OneDrive via Microsoft 365, Google Drive, Box) — for accessing documents that don't live on your local machine
  • CRM and project tools — Notion, HubSpot, Salesforce, Asana, Linear, and others, depending on what your team uses and where your real data lives

Once a connector is on, you can refer to it naturally in your prompts. Say "check what the team said in Slack about the launch" or "find the customer follow-up email from last quarter," and Claude knows where to look.

A note on tools that don't have a connector: for internal dashboards, vendor portals, or web apps behind a login, Claude in Chrome is the bridge. It's a browser extension that lets Claude read and interact with pages directly. We'll cover it in Module 3. For now, just know that "no connector" doesn't mean the data is out of reach. (Claude in Chrome may not be available on some enterprise plans.)

The permissions model

When you pick a folder, you automatically authorize Claude to read and write in it. For the tasks you run from that folder, Cowork has two permission modes. In the default mode, “Ask before acting,” Claude pauses for your okay before each action that touches the outside world: sending an email, posting a message, sharing a file. In “Act without asking,” it doesn't pause for those, so only switch to it for tools and tasks you trust. One thing is constant in both modes: Claude always asks before permanently deleting a file, and that prompt can't be skipped.
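
These rules are simple enough to write out as a small decision function. Treat it as a sketch of the behavior described in this lesson, not Cowork's actual implementation: the class and function names are made up, and sorting every action into these four categories is a simplifying assumption.

```python
from enum import Enum


class Mode(Enum):
    ASK_BEFORE_ACTING = "Ask before acting"    # the default
    ACT_WITHOUT_ASKING = "Act without asking"


class Action(Enum):
    """Assumption: a simplified, hypothetical grouping of actions."""
    READ_IN_FOLDER = "read a file in the folder"
    WRITE_IN_FOLDER = "create or edit a file in the folder"
    OUTSIDE_WORLD = "send an email, post a message, share a file"
    PERMANENT_DELETE = "permanently delete a file"


def asks_first(mode: Mode, action: Action) -> bool:
    """Hypothetical helper: does Claude pause for your okay?"""
    if action is Action.PERMANENT_DELETE:
        return True                            # always asks, in both modes
    if action is Action.OUTSIDE_WORLD:
        return mode is Mode.ASK_BEFORE_ACTING  # the only case the mode changes
    return False                               # authorized when you picked the folder


print(asks_first(Mode.ACT_WITHOUT_ASKING, Action.OUTSIDE_WORLD))     # False
print(asks_first(Mode.ACT_WITHOUT_ASKING, Action.PERMANENT_DELETE))  # True
```

The delete check comes first on purpose, so no mode setting can override it.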

The point of all this: you can hand Claude a substantial piece of work, knowing it won't take an action that surprises you. That's what "delegating, not just chatting" feels like, and it only works because the permissions model is checking actions in the background.

Try it now

The best way to understand this is to do it. Delegate one small task before you move on, both to confirm your setup works and to get a feel for Cowork.

Step 1 — Pick a folder with real work in it. Point Claude at an actual project: a client account, a deliverable you're in the middle of, a folder you'd be working in this week anyway. If you'd rather not point Claude at the live folder just yet, copy the contents into a new folder and use that. Just make sure to use real material, not toy files. Cowork is only as useful as the context it has, and the goal here is to feel that.

Step 2 — Connect one app. Start with the one where most of your work context lives. For many users, email and cloud storage (e.g. Google Drive, Box, M365) are the highest-value first connectors.

Step 3 — Ask Claude to summarize the contents of the folder. Something like:

Take a look at everything in this folder and write me a brief on what you've learned — what's in the folder, how the documents relate to one another, any surprising insights, or other information you think would be pertinent to share.

Step 4 — Read the brief and check it against your own knowledge. What did Claude catch that you might have missed? What did it miss or get wrong? What surprised you?
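
If you'd rather practice on a copy in Step 1, duplicating the folder in your file manager works fine. For a scripted version, here is a minimal sketch using Python's standard library; the function name, the "-practice" suffix, and the demo folder are made up for illustration.

```python
import shutil
import tempfile
from pathlib import Path


def make_practice_copy(live: Path) -> Path:
    """Hypothetical helper: copy a folder to a sibling named <name>-practice."""
    copy = live.with_name(live.name + "-practice")  # assumption: suffix is arbitrary
    shutil.copytree(live, copy)  # raises FileExistsError rather than overwriting
    return copy


# Demo on a throwaway folder with a made-up project name.
with tempfile.TemporaryDirectory() as tmp:
    live = Path(tmp) / "client-account"
    live.mkdir()
    (live / "notes.txt").write_text("real material", encoding="utf-8")
    practice = make_practice_copy(live)
    print(practice.name, sorted(p.name for p in practice.iterdir()))
    # prints client-account-practice ['notes.txt']
```

Point Claude at the copy, and the live folder stays untouched while you try things out.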

What’s next

In the next lesson, you'll learn to recognize the day-to-day work best suited for Cowork: the patterns to look for, and how to map your own workflows to them. By the end of it, you'll have a specific task picked out and ready to delegate.