Standing context: Global instructions and projects

Lesson 6 · 15 min

In this lesson

By the end, you’ll be able to:
  • Set global instructions so Claude starts every session already knowing how you work
  • Decide when a piece of work belongs in a project
  • Choose between the three ways to start a project

Onboard your new collaborator

When memory is on, Claude remembers things from your conversations on its own, and that memory also applies to Cowork tasks that run remotely. The context that reliably carries from task to task, though, is the context you set up deliberately: global instructions, which apply to every Cowork session, and projects, inside which Claude automatically builds memory from your conversations. Most people start with global instructions and add projects as recurring work emerges.

Global instructions: the brief that applies to every session

Global instructions are a standing brief. You write them once, in Settings, and Claude references them in every session: every chat and every scheduled task.

To set them up:

  1. Open Settings in Claude, search for instructions, and select Instructions for Claude. If a separate field named Global instructions is also listed, use that one for Cowork tasks.
  2. Write your brief and save.

What to put in it: who you are and what you do; the shorthand and acronyms you use (so Claude doesn't have to ask what "the QBR deck" is); and how you like output delivered (format, length, tone, etc.). The interactive below shows a few worked examples based on different roles.

[Interactive: worked examples of global instructions for different roles]

Your global instructions don't need to be complete on day one. As you work more with Cowork, you'll notice corrections you keep giving ("share the bottom line up front in your responses" or "don't use Oxford commas"). Those repeated corrections are good candidates for your global instructions.

Projects: a scoped workspace for a stream of work

Global instructions cover you. Projects cover what you're working on.

A project is a workspace tied to a specific stream of work, such as a customer, a recurring deliverable, or a launch. It has four parts: three you set up and one that Claude builds for you.

  • Instructions: like global instructions, but scoped to this project. ("This project is for our weekly transformation team meetings. The purpose is to gather data from across the organization and distill it into a slide deck each week.")
  • Scheduled tasks: recurring runs that belong to the project, such as the Friday status pull, the pre-meeting brief, or the end-of-month rollup. You set these up from a conversation inside the project, and they run with the project's context every time.
  • Context: one or more folders or links Claude should work from. Every conversation in the project has access to them.
  • Memory: what Claude learns from the conversations you have inside the project. It builds up over time as you work; you don't write it.

Memory is what sets projects apart. Outside a project, each session starts with only your global instructions, plus whatever Claude remembers on its own if the task runs remotely with memory on. Inside a project, every conversation adds to what Claude knows about that work, so the next task starts out already knowing the client's situation, last week's decisions, and what's still open.
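If it helps to see the layers side by side, here is a toy model of what a session starts with inside and outside a project. It is only a mental model, not how Cowork is built: the names Project, starting_context, and finish_conversation and the sample text are all hypothetical. It leaves out scheduled tasks and what Claude remembers on its own in tasks that run remotely with memory on.

```python
from dataclasses import dataclass, field
from typing import List, Optional, Sequence


@dataclass
class Project:
    """Hypothetical stand-in for a project, not a real Cowork object."""
    instructions: str                                  # you write these
    context: List[str] = field(default_factory=list)   # folders or links you add
    memory: List[str] = field(default_factory=list)    # builds up as you work


def starting_context(global_instructions: str,
                     project: Optional[Project] = None) -> List[str]:
    """List what a new session begins with, in no particular order."""
    layers = [global_instructions]      # applies to every session
    if project is not None:
        layers.append(project.instructions)
        layers.extend(project.context)
        layers.extend(project.memory)
    return layers


def finish_conversation(project: Optional[Project], learned: Sequence[str]) -> None:
    """Add what a conversation taught to project memory, if there is a project."""
    if project is not None:
        project.memory.extend(learned)


# Hypothetical sample values.
brief = "Lead with the recommendation."
account = Project("Prep for weekly client calls.", context=["client-notes/"])

first_task = starting_context(brief, account)
finish_conversation(account, ["Client chose option B last week."])
second_task = starting_context(brief, account)
no_project = starting_context(brief)

print(first_task)
print(second_task)  # same as first_task, plus last week's decision
print(no_project)   # only the global brief
```

In this sketch, second_task carries the decision from the first conversation without anyone restating it, while no_project holds nothing but the brief.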

Review the examples below to get a sense of what makes up a Cowork project.

[Interactive: example Cowork projects]

Some streams of work that suit a project:

  • A client or account. The project holds the folder of meeting notes and deliverables, plus the standing instructions for the account. Every meeting prep, follow-up, and review draft happens inside the project, and Claude learns the history of the relationship as it goes.
  • A recurring deliverable. The monthly report, the quarterly review, the weekly leadership update. Each cycle is a new conversation inside the same project, so it automatically builds on the insights from the previous one.
  • A launch or initiative. The redesign, the migration, the new program rollout. Briefs, decisions, status updates — the whole thread of the work in one place until it ships.

Three ways to start a project

There are three ways to create a project, depending on where the materials already live:

  • From scratch — start empty, add instructions and context as you go.
  • From an existing folder on your computer — point the project at a folder you already work out of. The folder becomes the project's working directory.
  • From an existing project — if you've already built up a project in your conversations with Claude, start from it so its instructions and knowledge carry over.

To create a project, click Projects in the sidebar, then New project, and choose whichever option makes setup easiest. You can change the working folder, instructions, and connectors at any time.

Try it now

Put both layers in place: global instructions for you, and one project for a stream of work you're in right now.

  1. Write a first-pass global instructions block. Don't overthink it — just start with a few sentences.

    A useful starter:

    I'm a [role] at [company], working on [main 1–2 streams of work]. Here are some common [acronyms/shorthand] you need to know. Most of my deliverables are [docs, decks, briefs, models — whatever]. I want updates and briefs concise — lead with the recommendation, keep background to one paragraph. I like to review the .md previews before creating the final document file.

  2. Create a project for one stream of work. Pick something recurring — a customer account, a monthly deliverable, a current initiative. Point it at the folder where the materials already live, or start fresh if there isn't one yet.

What’s next

In the next lesson, you'll meet skills: a way to teach Claude the processes you and your team rely on, so specialized work gets done your way automatically.