Best practices for working safely

Lesson 11 · 9 min

In this lesson
By the end, you’ll be able to:
  • Set up your workspace so the important stuff stays protected
  • Write prompts that don't leave room for the wrong action
  • Recognize the moments when "stop and think" matters more than speed

Your part in working safely with Cowork

You already know from Lesson 2 that Claude always asks before deleting and, in the default permission mode, before sending or sharing too. That's the floor. This lesson covers what you add on top: the pre-emptive moves that keep an autonomous tool with file, app, and connector access from doing something you didn't intend.

Set up so mistakes can't reach what matters

The single highest-leverage move is choosing the folder you point Claude at. That folder is the boundary for what Claude can read, write, and (with your confirmation) delete.

  • Use a dedicated working folder, not a catch-all. Pointing Claude at Documents, Downloads, or Desktop is the equivalent of letting a new colleague rummage through every file you have. Make a folder for the work. Move (or copy) in what's needed. Point Claude there.
  • Back up anything irreplaceable before you start. If a file matters and can't be regenerated (old client deliverables, contracts you can't get re-issued, anything you'd be sorry to lose), make sure a copy lives somewhere Cowork can't reach: a cloud backup, a separate folder, a drive that isn't connected. Claude won't delete without asking, but clicking through the wrong confirmation costs you the file.
  • Test new workflows on copies first. For example, if you're building a scheduled task that'll run every Friday, do the first run against a copy of the data. Once you've seen it behave, point it at the live folder.
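
If you're comfortable with a short script, these three habits can be combined into one step you run yourself before opening Cowork. This is a minimal sketch, not a Cowork feature: the names sha256, stage_files, work_dir, and backup_dir are hypothetical, and it assumes the files you pick have distinct names.

```python
import hashlib
import shutil
from pathlib import Path


def sha256(path: Path) -> str:
    """Return the SHA-256 hex digest of a file's contents."""
    return hashlib.sha256(path.read_bytes()).hexdigest()


# Hypothetical helper for illustration; not part of Cowork.
def stage_files(files: list[Path], work_dir: Path, backup_dir: Path) -> list[Path]:
    """Copy files into a backup folder and a working folder; return the working copies."""
    work_dir, backup_dir = work_dir.resolve(), backup_dir.resolve()

    # A backup inside the working folder is still within reach, so refuse it.
    if backup_dir == work_dir or work_dir in backup_dir.parents:
        raise ValueError("backup_dir must be outside work_dir")

    work_dir.mkdir(parents=True, exist_ok=True)
    backup_dir.mkdir(parents=True, exist_ok=True)

    staged = []
    for src in files:
        expected = sha256(src)
        # Back up first, then make the working copy. The original is only read.
        for folder in (backup_dir, work_dir):
            dest = folder / src.name
            if dest.exists():
                raise FileExistsError(dest)  # never overwrite silently
            shutil.copy2(src, dest)
            if sha256(dest) != expected:
                raise OSError(f"copy does not match original: {dest}")
        staged.append(work_dir / src.name)
    return staged
```

You would then point Claude at work_dir only. Because the files are copied rather than moved, a bad first run costs you a copy, not the original.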

Write prompts that leave no room for the wrong action

How you ask matters as much as what folder you point at.

  • Be specific about destructive verbs. "Cut the section" can be read as "remove from view" or "delete from the file." "Update the file" can mean "rewrite it" or "add to it." If the wrong reading would be irrecoverable, name what you mean: "Remove the section from the draft, but keep the file." "Add a new appendix; don't rewrite the existing sections."
  • Name the bounds in the prompt. "Only the 3 most recently updated files in this folder." "Only contracts that closed in Q3." "Don't message anyone — draft only." This narrows what Cowork is doing and gives you a clear line for spotting drift.
  • Keep scheduled tasks to drafts at first. Scheduled tasks run while you're not watching. Until you're confident a task runs the way you need it to, prompt it to draft for your review rather than send on your behalf.
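
To make those habits concrete, here is a rough sketch that flags ambiguous verbs in a draft prompt and turns "the 3 most recently updated files" into an explicit list of names. The helper names are hypothetical, the verb list beyond "cut" and "update" is an assumption, and "recently updated" is assumed to mean the file's modification time.

```python
import re
from pathlib import Path

# Assumption: an illustrative, incomplete list. Add the verbs you tend to use.
AMBIGUOUS_VERBS = ("cut", "update", "clean up", "clear", "replace")


# All three helpers are hypothetical; none is part of Cowork.
def flag_verbs(prompt: str) -> list[str]:
    """Return the listed verbs that appear as whole words in the prompt."""
    text = prompt.lower()
    return [v for v in AMBIGUOUS_VERBS if re.search(rf"\b{re.escape(v)}\b", text)]


def most_recent(folder: Path, n: int = 3) -> list[Path]:
    """Return the n files in folder with the newest modification time."""
    files = [p for p in folder.iterdir() if p.is_file()]
    return sorted(files, key=lambda p: p.stat().st_mtime, reverse=True)[:n]


def bounded_prompt(task: str, files: list[Path]) -> str:
    """Append an explicit file scope and a draft-only rule to the task."""
    names = ", ".join(p.name for p in files)
    return f"{task}\nOnly use these files: {names}.\nDon't message anyone; draft only."


print(flag_verbs("Cut the section and update the file"))  # ['cut', 'update']
```

A flagged verb is a cue to reword, and an empty result doesn't prove the prompt is safe. Naming the files outright also gives you a list to compare against what Claude actually opens.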

In the moment: the three checks that catch the rest

Read the plan as soon as it appears. When Claude starts a task, it lays out what it's going to do in the progress tab. Skim it and ask: Does the plan make sense? Are the steps in the right order? Is it using the right sources? Redirect as necessary.

Watch for unexpected patterns. You don't need to validate every command. But if Claude is touching files or sites you didn't mention, or the scope is creeping past what you asked for, stop the task. "Something feels off" is a real signal; pay attention to it.

Approve confirmation prompts deliberately. Stay in “Ask before acting” for anything that sends, posts, or shares — and when a confirmation prompt does appear, read it. Most mistakes don't happen because the safeguards failed; they happen because someone clicked through a confirmation that wasn't quite the action they intended. The dialog exists because the action matters — treat it that way.
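
One way to back up the second check, watching for unexpected patterns, is to fingerprint the working folder before a task and compare it afterward. This is a minimal sketch, assuming the folder is small enough to hash in full; snapshot, out_of_scope, and allowed are hypothetical names, not Cowork features.

```python
import hashlib
from pathlib import Path


# Hypothetical helpers for illustration; not part of Cowork.
def snapshot(folder: Path) -> dict[str, str]:
    """Map each file's path (relative to folder) to a hash of its contents."""
    return {
        p.relative_to(folder).as_posix(): hashlib.sha256(p.read_bytes()).hexdigest()
        for p in folder.rglob("*")
        if p.is_file()
    }


def out_of_scope(
    before: dict[str, str], after: dict[str, str], allowed: set[str]
) -> dict[str, list[str]]:
    """List files added, removed, or changed that are not in the allowed set."""
    added = after.keys() - before.keys()
    removed = before.keys() - after.keys()
    # Present in both snapshots, but with different contents.
    changed = {f for f in before.keys() & after.keys() if before[f] != after[f]}
    return {
        "added": sorted(added - allowed),
        "removed": sorted(removed - allowed),
        "changed": sorted(changed - allowed),
    }
```

Take one snapshot before the task and one after, and pass in the files your prompt named as allowed. This only reveals file changes after the fact; it can't see reads, sites visited, or messages sent, so it supplements watching the task and reading confirmations rather than replacing them.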

When Cowork isn't the right tool

A short list:

  • Regulated workflows that need an audit trail. Cowork activity isn't captured in audit logs or data exports; the Compliance API does return Cowork session transcripts, but only for Claude Enterprise organizations.
  • Anything you wouldn't trust a smart, quick colleague to do unsupervised. Sending the legal doc to a counterparty, posting the public announcement, pushing a customer-facing change. Claude can prepare; you ship.
  • Highly sensitive personal data outside the boundary your IT team has explicitly approved.

Go deeper

"Use Claude Cowork safely" is a valuable resource for learning what to do, and what not to do, when working with Claude in Cowork. It covers the remaining situations that warrant more thought, so you understand both the built-in guardrails and what you remain responsible for as Claude acts on your behalf.

Lesson reflection

As you think about the tasks you're going to hand to Cowork:

  • Which folder would you point Claude at — and is there anything inside it that shouldn't be reachable, or anything irreplaceable that needs to be backed up first?
  • Is there a destructive verb in the prompt you'd write that you'd want to be more specific about?

What’s next

In the next lesson, you'll learn how to make sure the skills and plugins you build actually behave — using lightweight evals to check their output before you rely on them or share them with anyone else.