Plugins: Encode your team's expertise

Lesson 8 · 15 min

In this lesson

By the end, you’ll be able to:
  • Define a plugin and what it bundles together
  • Recognize the two shapes plugins take
  • Install or customize a plugin against a real piece of your work

Watch what a plugin unlocks

Cowork and Plugins: Helping enterprises move faster

The video shows what changes when a team's workflow stops being one person's playbook and becomes a shared toolkit anyone can install.

Key takeaways

  • A plugin is a packaged set of skills built around a job. Where a skill is one playbook, a plugin bundles several skills, plus the connectors and subagents they depend on. (A subagent is a purpose-built helper a skill can spin up to handle one part of the work in its own context, such as a research subagent for a research step or a drafting subagent for a drafting step.)
  • Plugins teach Claude your team's way of working. Install a finance plugin and Claude knows the way your team analyzes equities. Install a legal plugin and it knows your contract playbook. The expertise travels with the install, not the person.
  • Anthropic publishes plugins for common roles, including finance, legal, sales, marketing, customer support, and product management. You can install one off the shelf, customize it, or build your own.
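
If it helps to picture what gets bundled, here is a minimal sketch that models a plugin as a job plus a list of skills, each with its own connectors and subagents. It is a mental model only, not Cowork's actual plugin format. The Skill and Plugin classes and the connector and subagent names are all hypothetical.

```python
from dataclasses import dataclass, field


@dataclass
class Skill:
    """One playbook (hypothetical model, not Cowork's real format)."""
    name: str
    connectors: set[str] = field(default_factory=set)
    subagents: set[str] = field(default_factory=set)


@dataclass
class Plugin:
    """Several skills packaged around one job (hypothetical model)."""
    job: str
    skills: list[Skill]

    def connectors(self) -> set[str]:
        # Collect every connector that any skill depends on, without duplicates.
        return set().union(*(skill.connectors for skill in self.skills))

    def subagents(self) -> set[str]:
        # Collect every subagent that any skill can spin up, without duplicates.
        return set().union(*(skill.subagents for skill in self.skills))


# All connector and subagent names are hypothetical.
legal = Plugin(
    job="Contract work for our legal team",
    skills=[
        Skill("nda-triage", connectors={"docs"}, subagents={"research"}),
        Skill("contract-review", connectors={"docs", "email"}, subagents={"drafting"}),
    ],
)

print(sorted(legal.connectors()))  # ['docs', 'email']
print(sorted(legal.subagents()))   # ['drafting', 'research']
```

In this model, two skills can share a connector, and the plugin lists it only once.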

Two kinds of plugins

Plugins come in two shapes, both useful and both common.

Shape 1: An end-to-end process bundled together. When the work has many sequential steps, you can package the skills for each step into a plugin so the whole process runs as one. For example, a monthly-close plugin might include separate skills for pulling the actuals, building the variance table, and drafting the board memo, each one a step in the larger workflow. Anyone on the team who installs the plugin gets the entire process, done the way you do it.
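
One way to picture this shape is as a pipeline in which each step hands its result to the next. The sketch below uses plain Python functions as stand-ins for the three monthly-close skills. It illustrates the idea rather than how Cowork runs a plugin; the function names and all figures are hypothetical.

```python
# Hypothetical stand-ins for skills; each takes the work so far and adds to it.

def pull_actuals(work: dict) -> dict:
    # Placeholder figures; a real skill might fetch these through a connector.
    return {**work, "actuals": {"revenue": 120, "costs": 90}}


def build_variance_table(work: dict) -> dict:
    # Needs the actuals from the previous step: variance = actual - budget.
    variance = {
        line: work["actuals"][line] - planned
        for line, planned in work["budget"].items()
    }
    return {**work, "variance": variance}


def draft_board_memo(work: dict) -> dict:
    # Needs the variance table from the previous step.
    parts = [f"{line} {delta:+d} vs. budget" for line, delta in work["variance"].items()]
    return {**work, "memo": "Board memo: " + "; ".join(parts)}


# The order of this list is the process.
MONTHLY_CLOSE = [pull_actuals, build_variance_table, draft_board_memo]


def run_process(steps, work: dict) -> dict:
    # Run the steps in sequence, passing each result to the next step.
    for step in steps:
        work = step(work)
    return work


result = run_process(MONTHLY_CLOSE, {"budget": {"revenue": 100, "costs": 95}})
print(result["memo"])  # Board memo: revenue +20 vs. budget; costs -5 vs. budget
```

Order matters here: the memo step has nothing to work with until the variance table exists, which is why the steps are worth packaging as one process.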

Shape 2: A team's most-used skills bundled together. When the team has a set of recurring jobs, you can bundle the skills for the most important ones into a single plugin. For example, a finance plugin might include separate skills for variance analysis, financial modeling, investment-memo drafting, and quarterly reports. These skills don't depend on each other; they're simply the ones the team reaches for most. Bundling them means new teammates install one thing and have the team's whole toolkit.
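
This shape looks more like a toolbox: you pick one skill by name and use it on its own. Here is a minimal sketch with two of the finance skills modeled as plain Python functions. It is an analogy, not Cowork's internals; the skill names, function names, and figures are hypothetical.

```python
# Hypothetical stand-ins for independent skills; neither needs the other's output.

def variance_analysis(actual: int, budget: int) -> int:
    # Positive means above budget, negative means below.
    return actual - budget


def financial_model(start: float, growth: float, periods: int) -> list[float]:
    # Assumed toy model: constant compound growth per period.
    return [round(start * (1 + growth) ** n, 2) for n in range(1, periods + 1)]


# The plugin as a lookup table: no order, just the team's go-to skills.
FINANCE_TOOLKIT = {
    "variance-analysis": variance_analysis,
    "financial-model": financial_model,
}


def use_skill(name: str, **inputs):
    # Look up a single skill by name and run only that one.
    return FINANCE_TOOLKIT[name](**inputs)


print(use_skill("variance-analysis", actual=120, budget=100))          # 20
print(use_skill("financial-model", start=100, growth=0.1, periods=2))  # [110.0, 121.0]
```

Because the skills are independent, you can add or remove one without touching the rest.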

What matters in either shape is that a plugin is a package built around workflows. "Renewal prep for our customer success team" is a plugin. "Equity research for our fund" is a plugin. "The monthly board cycle for the CFO's office" is a plugin.

Install a plugin from the Anthropic marketplace

Anthropic publishes plugins for the most common roles in knowledge work, each one built and maintained as a starting point you can use as-is or shape to your team. Find them in Customize → Plugins in Cowork. Browse for the plugin that matches your work, click Install, and approve the connectors the plugin uses. The plugin's skills become available immediately.

Customize a plugin to fit your team

A plugin from the marketplace is a strong default, not a final answer. The skills and connectors inside use a generic version of the workflow; your team has its own templates, definitions, and steps. You can shape any installed plugin to match.

After you've installed the plugin, go back to Customize → Plugins → [Plugin name] and click Customize. This opens a new Cowork task where you and Claude work together to tailor the plugin. In your starter prompt, point Claude to specific assets, share context, or upload the examples you want it to use as a base. Claude then updates the plugin to reflect your team's context.

For example, you could say something like:

Here are our last three red-lined NDAs. Update the /nda-triage skill in this plugin so the format and tone match these.

Claude adapts the plugin in place. The more you shape it to your team's actual work, the more useful it becomes.

Build your own plugin

If your team has a workflow that doesn't fit any existing plugin, you can build one by working with Cowork. Cowork bundles the skills the workflow needs, includes any connectors they depend on, and packages the plugin for easy installation into your instance of Cowork.

Most teams start small: one skill for the most repetitive task, then another. Once the bundle has three or four skills and the connectors that matter, it's a plugin worth sharing. You'll learn how to share it with your team in Lesson 13.

Your admin may have already published plugins for your organization, so check the Directory (Customize → Plugins) before you build anything yourself.

Try it now

Let's find the plugins that fit your work. In a new Cowork conversation, type:

/setup-cowork

The skill starts a short interview. Claude asks about the type of work you do, then suggests the plugin that best fits your needs. You can add the plugin right from chat and test it in the same conversation. Once it's installed, customize it for your team.

What’s next

You've now made Cowork yours for one piece of your work. The next module is about extending Cowork beyond the desktop: into your browser, and into the Microsoft 365 (M365) apps where a lot of the work lands.