Claude Academy
Quiz 1 of 1 · Introduction to Claude Cowork
Quiz on Claude Cowork
Quiz · 8 min
Meet Claude Cowork
    What is Claude Cowork
    Setting up Claude Cowork
    What Claude Cowork can do for you
    Hand Claude Cowork your first task

Make Claude Cowork yours
    Get better results faster
    Standing context: Global instructions and projects
    Skills: Teach Claude Cowork your way
    Plugins: Encode your team's expertise

Use Claude wherever you work
    Claude in Chrome
    Claude for Microsoft 365

Sharing and safety in Claude Cowork
    Best practices for working safely
    Validating skills for plugins
    Share what you build with your team
    Wrap up and next steps

Check your understanding
    Quiz on Claude Cowork
Completion badge