Share what you build with your team

Lesson 13 · 8 min

In this lesson

By the end, you’ll be able to:
  • Explain how plugins get distributed across an Enterprise organization
  • Apply a few good habits for keeping a shared plugin healthy over time

Scaling workflows across your team

By this point, your team has a handful of skills that have earned their place. They started as someone's personal way of working, they've been run through evals, and they hold up on more than one person's use cases.

To scale those skills across the whole team efficiently, you bundle them into a plugin, as you learned in Lesson 8. This lesson is about the next step: getting that plugin to everyone who needs it.

Distributing a plugin in your organization

Inside a larger company, the recommended way to share a plugin is through your organization's private marketplace — a catalog of company-approved plugins that an admin manages.

In practice, distribution is a hand-off. You bring the plugin to whoever owns the marketplace for your org — that might be a team lead, an enablement or operations owner, or IT — and they publish it. When they do, they choose how it lands for everyone else:

  • Available to install — it appears in the company Directory and people can install it if they want it.
  • Installed by default — it's already installed for everyone; they can turn it off.
  • Required — it's installed and stays on; useful for things like compliance checks that everyone needs to run the same way.

From your teammates' seat, the plugin simply shows up in their Directory labeled as coming from your company, alongside the public Anthropic ones. They can use it and turn it off (unless it's required), but they can't edit it — updates flow from whoever maintains it.
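
If it helps to see those rules side by side, here is a minimal sketch of what each distribution option means for a teammate. The names Distribution, TeammateView, and teammate_view are hypothetical, made up for illustration; this is a model of the rules in this lesson, not a real admin setting or product API.

```python
from dataclasses import dataclass
from enum import Enum


# Hypothetical names: a model of the lesson's rules, not a product API.
class Distribution(Enum):
    AVAILABLE = "available to install"
    DEFAULT = "installed by default"
    REQUIRED = "required"


@dataclass(frozen=True)
class TeammateView:
    preinstalled: bool
    can_turn_off: bool
    can_edit: bool


def teammate_view(mode: Distribution) -> TeammateView:
    return TeammateView(
        # Only "available" plugins wait for the teammate to install them.
        preinstalled=mode is not Distribution.AVAILABLE,
        # Only "required" plugins must stay on.
        can_turn_off=mode is not Distribution.REQUIRED,
        # Teammates never edit; updates come from the maintainer.
        can_edit=False,
    )


for mode in Distribution:
    print(mode.value, teammate_view(mode))
```

Seen this way, the option the marketplace owner picks settles two questions: is the plugin already there, and can people switch it off? Editing stays with the maintainer in every case.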

What this looks like for you depends on what your admin has set up. Some organizations have a marketplace running and a clear owner to hand things to; others haven't set one up yet. Match what you see in your org to the distribution path that fits, and find out who to talk to if the marketplace isn't live yet.

Habits worth keeping

A short set of practices that prevent a shared plugin from quietly going stale:

  • One owner. Every shared plugin has a named person who reviews changes, runs the evals after edits, and decides when to update or retire it.
  • Evals before every publish. Treat the eval loop as the gate — if the cases you care about don't hold up after a change, don't push it to everyone.
  • Name skills and plugins specifically. "meeting-prep" may collide with three other meeting-prep skills in your organization's Directory. "sales-customer-renewal-prep" is far less likely to.
  • Set a review rhythm. Quarterly is a reasonable starting point for checking what's installed, what's actually getting used, and what's gone stale. Retire what nobody runs, and update the rest where people have flagged improvements.
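
These habits can be written down as a checklist an owner runs before handing off an update. What follows is a minimal sketch, assuming you track each plugin's owner, eval results, and last review date yourself. The Plugin record, both functions, the 91-day interval, and the sample data are all hypothetical, not part of any real tool.

```python
from dataclasses import dataclass
from datetime import date, timedelta

# Assumption: "quarterly" is approximated as 91 days.
REVIEW_INTERVAL = timedelta(days=91)


# Hypothetical record of what an owner might track for a shared plugin.
@dataclass
class Plugin:
    name: str
    owner: str
    skills: list[str]
    eval_results: dict[str, bool]  # eval case -> did it pass?
    last_reviewed: date


def publish_blockers(plugin: Plugin, names_used_elsewhere: set[str]) -> list[str]:
    """Return the reasons not to publish; an empty list means go ahead."""
    blockers = []
    if not plugin.owner.strip():
        blockers.append("no named owner")
    # Having no evals at all also fails the gate.
    if not plugin.eval_results:
        blockers.append("no evals run")
    for case, passed in plugin.eval_results.items():
        if not passed:
            blockers.append(f"failing eval: {case}")
    # Check the plugin name and each skill name against other plugins' names.
    for name in [plugin.name, *plugin.skills]:
        if name in names_used_elsewhere:
            blockers.append(f"name already in use: {name}")
    return blockers


def review_due(plugin: Plugin, today: date) -> bool:
    """True once a full review interval has passed since the last review."""
    return today - plugin.last_reviewed >= REVIEW_INTERVAL


# Hypothetical sample data.
draft = Plugin(
    name="sales-toolkit",
    owner="",
    skills=["meeting-prep", "sales-customer-renewal-prep"],
    eval_results={"renewal call": True, "new account": False},
    last_reviewed=date(2025, 1, 6),
)
print(publish_blockers(draft, {"meeting-prep"}))
# ['no named owner', 'failing eval: new account', 'name already in use: meeting-prep']
print(review_due(draft, date(2025, 4, 14)))
# True
```

Returning every blocker at once, rather than stopping at the first, gives the owner the full to-do list in one pass.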

Lesson reflection

Think about the skills you and your immediate teammates rely on most in Cowork today.

  • Which two or three would be the first candidates to bundle into a team plugin?
  • Who in your organization is the person you'd bring that plugin to — the one who could get it onto the marketplace?

If you don't know the answer to the second question yet, that's your real next step.

What’s next

In the final lesson, you'll get a quick recap of the arc you've just been through and the next moves to keep the momentum going.