Hand Claude Cowork your first task

Lesson 4 · 25 min

In this lesson

By the end, you’ll be able to:
  • Walk a Cowork task end-to-end, from delegation through mid-task steering to final review
  • Respond to Cowork's clarifying questions in a way that produces better output
  • Course-correct when Claude heads in the wrong direction

Watch one go end-to-end

This video walks through a single, real piece of work from delegation to deliverable: the prompt, the clarifying questions Claude asks, the moment the user reroutes mid-task, and the finished result at the end. Notice the rhythm — it's less like prompting a chatbot and more like briefing a smart colleague who's about to disappear into a task and come back with something done.

Key takeaways

  • Claude asks before it commits. Most non-trivial tasks start with a clarifying question or two. The questions aren't friction; they're how Claude closes context gaps before the work starts.
  • You can steer mid-task. If Claude is heading in the wrong direction, jump in. You don't have to wait for it to finish and start over.
  • The finished deliverable is the artifact, not the chat. Claude makes changes to the files on your computer. Your job at the end is to review those changes the way you'd review a colleague's work.

Delegate your first task

You picked a task in an earlier lesson. Now it leaves your plate. Open Claude, choose where the task's context lives (a folder on your computer if you're in the desktop app, otherwise a project), turn on any connectors that hold relevant context, and write your prompt.

A good Cowork prompt does three things:

  • Names the deliverable. "A one-page brief," "a slide for the QBR," "a ranked list with notes per candidate." Specifics about format and length save you from having to regenerate.
  • Names the inputs. Which folder, which channels, which date range, which application. Cowork is only as good as the context you point it at.
  • Names the nuances Claude needs to get the job done. "I want to see base, best, and worst case scenarios that also account for the 3 new locations we opened in Q3 last year." That one sentence tells Claude what kind of output you want and supplies insight from your expertise that Claude might not see on its own.
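
You write Cowork prompts in plain language, but if it helps to see the three parts as a template, here's a minimal sketch in Python. The CoworkBrief class, its section labels, and the folder and channel names are all hypothetical, made up for illustration; none of it is a Cowork API or a required prompt format.

```python
from dataclasses import dataclass, field


@dataclass
class CoworkBrief:
    """Hypothetical helper (not a Cowork API) holding the three parts of a prompt."""

    deliverable: str                                  # format and length
    inputs: list[str]                                 # folders, channels, date ranges
    nuances: list[str] = field(default_factory=list)  # what only you would know

    def render(self) -> str:
        # Refuse to build a prompt that skips the deliverable or the inputs.
        if not self.deliverable.strip() or not self.inputs:
            raise ValueError("name the deliverable and at least one input")
        # Assumption: these section labels are just one readable layout.
        lines = [f"Deliverable: {self.deliverable}", "Inputs:"]
        lines += [f"- {item}" for item in self.inputs]
        if self.nuances:
            lines.append("Keep in mind:")
            lines += [f"- {note}" for note in self.nuances]
        return "\n".join(lines)


brief = CoworkBrief(
    deliverable="A one-page brief",
    # Hypothetical folder and channel names.
    inputs=["The Forecasts folder", "The #finance channel, last 90 days"],
    nuances=[
        "Show base, best, and worst case scenarios",
        "Account for the 3 new locations we opened in Q3 last year",
    ],
)
print(brief.render())
```

The check at the top of render is the habit worth borrowing: if you can't name the deliverable and at least one input, the prompt probably isn't ready to hand off.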

If you're used to prompting a chatbot, this will feel like more upfront work, and it is. The trade is that the back-and-forth mostly happens before Claude starts, instead of across five rounds of "actually, can you also..."

Answer the clarifying questions

Claude asks questions to resolve ambiguities in your objectives before it starts the work. When you're chatting, you collaborate as you go, and context shows up turn by turn. When you delegate to Cowork, Claude goes off and returns with a completed artifact, so it uses these questions to surface any gaps in its understanding before it dives in.

Most are easy: Claude presents a couple of options and you click the one that fits. If none of the options fit, you can answer in your own words.

Steer mid-task

Watch Cowork's plan and progress as it works. If it's going off-track — wrong source, wrong format, wrong tone — interrupt. You can also stop the run if it's substantially off, refine the prompt, and start again with what you've learned. Most people's instinct from chatting is to wait until the response is done and then regenerate. Resist that. Cowork is built for course corrections, and the cost of a redirect is low.

Review the finished deliverable

When Claude is done, you can preview the file in the app. It's also saved in your folder, so you can open it there directly.

Review it the way you'd read a draft from someone you trust but don't yet fully know — with your discernment turned on. Things to check, especially the first few times:

  • Does it meet the actual objective? Or did it produce something subtly different from what you asked for?
  • Are the facts accurate? If Claude references facts or figures, confirm they're correct by reviewing the source material. Start by asking Claude to identify the docs it pulled from, then check them yourself.
  • Does anything sound made up? A specific date, name, or quote that you can't trace to an input is a flag, not a feature.
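
The last two checks come down to one question: can you trace each specific back to an input? Here's a minimal sketch of that idea, assuming the draft and its sources are available as plain text. The untraced function and the sample sentences are hypothetical, and the simple exact matching is a stand-in for illustration, not something Cowork does for you.

```python
import re

# Assumption: figures look like 3, 1,200, 4.5, or 12%, and quotes use straight double quotes.
NUMBER = re.compile(r"\d+(?:[.,]\d+)*%?")
QUOTE = re.compile(r'"([^"]+)"')


def untraced(draft: str, sources: list[str]) -> list[str]:
    """Hypothetical helper: list figures and quotes in the draft that no source contains."""
    corpus = "\n".join(sources)
    # Compare whole number tokens so that "3" does not match inside "13".
    known_numbers = set(NUMBER.findall(corpus))
    flags = [n for n in NUMBER.findall(draft) if n not in known_numbers]
    # A quote counts as traced only if it appears word for word in a source.
    flags += [q for q in QUOTE.findall(draft) if q not in corpus]
    return flags


# Made-up sample text, for illustration only.
sources = [
    "We opened 3 new locations in Q3.",
    "Revenue grew 12% year over year.",
]
draft = 'Revenue grew 15% after 3 new locations opened. The CFO called it "a record quarter".'
print(untraced(draft, sources))  # ['15%', 'a record quarter']
```

A match only shows that a figure exists somewhere in the inputs, not that it was used correctly, and a figure Claude calculated from the inputs would be flagged too. Treat the output as a list of things to look up, not a verdict.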

If the draft is mostly right, tell Claude what to change rather than starting over. Claude remembers the conversation and edits faster than it regenerates.

If the draft is wrong in a load-bearing way, the prompt was probably missing a load-bearing piece of context. Point Claude to that missing context and ask it to revise.

Try it now

Take the task you identified in Lesson 3, or pick one now. Hand it to Cowork using the process you just walked through: name the deliverable, the inputs, and any nuance; answer the clarifying questions specifically; steer if it drifts; and review the result with your discernment on. The first run teaches you the most.

What’s next

You've now done it once. In Module 2, you'll start making Cowork yours — keeping the context that worked, the workflows you want repeated, and the expertise your team relies on, so you don't re-supply it every time you start a task.