What you've covered
The throughline: Cowork goes beyond chat by letting you delegate real work. Everything else in the course builds on that.
Try it now
Pick one of these to do this week.
- Set up memory. Write a five-sentence global instructions block, or create a project for a stream of work you're already in.
- Schedule a task or run Cowork in the cloud. Take a recurring deliverable and put it on a regular schedule. Or run Cowork in the cloud (in beta, on eligible plans) so that the next time a task comes to mind off-hours, you can hand it off from your phone.
- Install a plugin. Go to Customize → Plugins, install the plugin closest to your role, and run it against this week's version of your work.
- Try Claude in Chrome or M365. Pick the surface where most of your real work happens, install it, and use it on one task.
- Share something you built. Show your team a use case you found valuable, a workflow that produced great results, or a skill you've built. Your example could be what they need to get more comfortable working with Claude.
Go deeper
A few learning paths worth knowing about:
- AI Fluency: Framework & Foundations. The foundations of working effectively with AI: prompting, evaluating output, and knowing when AI is and isn't the right tool.
- AI Capabilities and Limitations. A deeper survey of what generative AI tools can do across modalities and surfaces.
- Claude 101. The companion course on using Claude across all surfaces.
- Claude use-case library. Filter to Claude Cowork for ideas and inspiration on what to delegate next.