In this lesson

By the end, you’ll be able to:
  • Define Claude Cowork and explain what makes it a different way of working with Claude
  • Understand Cowork as Claude working in your environment: on your files, in your apps, and with your tools
  • Tell Chat, Cowork, and Code apart, and know which to reach for when

Introducing Cowork

Introducing Cowork: Claude Code for the rest of your work

This video introduces Claude Cowork and the type of work it's built to do. Notice how Cowork functions: not as a smarter chatbot, but as a different way of working with Claude entirely.

Key takeaways

  • Cowork is Claude built for the work, not just the answer. It meets you where you work, whether that's locally on your machine, in your cloud apps, or in your browser.
  • Cowork is about delegating. Chat is still where you go to think out loud, draft, or ask. Cowork adds something new: the ability to describe an outcome and have Claude plan, execute, and deliver the whole thing.
  • Cowork is built for multi-step, longer-running work. When a task spans several tools, takes a while to complete, and ends in a real artifact, Cowork is designed to handle that whole arc end-to-end.
  • You stay in control. Claude shows you its plan before it starts, by default asks before it takes actions that matter (sending, deleting, sharing), and lets you steer at any point.
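
The "you stay in control" pattern can be pictured as a small approval gate. What follows is a minimal sketch of the idea, not Cowork's actual permissions code: the names Step, run_plan, and approve, along with the sample files, are hypothetical. Only the three gated actions (sending, deleting, sharing) come from the lesson.

```python
from dataclasses import dataclass
from typing import Callable

# Assumption: an illustrative model only, not Cowork's real implementation.
# These are the three consequential actions named in the lesson.
NEEDS_APPROVAL = {"send", "delete", "share"}


@dataclass(frozen=True)
class Step:
    """One step in a plan (hypothetical structure)."""
    action: str
    target: str


def run_plan(plan: list[Step], approve: Callable[[Step], bool]) -> list[str]:
    # Show the whole plan before doing anything.
    print("Plan:")
    for number, step in enumerate(plan, start=1):
        print(f"  {number}. {step.action} {step.target}")

    log = []
    for step in plan:
        # Ask only for consequential actions; skip the step if declined.
        if step.action in NEEDS_APPROVAL and not approve(step):
            log.append(f"skipped: {step.action} {step.target}")
            continue
        log.append(f"done: {step.action} {step.target}")
    return log


# Hypothetical task: the user declines every approval request.
plan = [
    Step("read", "notes.txt"),
    Step("write", "summary.docx"),
    Step("send", "summary email"),
]
log = run_plan(plan, approve=lambda step: False)
print(log)
```

In this sketch the read and write steps go ahead on their own, while the send step goes through only if you say yes.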

What Cowork actually is

Cowork is a mode of Claude inside the desktop app where Claude works on tasks alongside you. You point it at a folder on your computer, connect the apps where your work lives (Gmail, Slack, Google Drive, your calendar), and describe what you want done. Claude makes a plan, works through the steps, uses the tools and files it needs, and saves a real deliverable back to your folder. You can also run Cowork in the cloud (in beta, on eligible plans) to start and check on tasks from the web and the Claude mobile app.

The mental model that matters most: Cowork is about delegating, not just chatting. Chat is still where you'll go to think through problems, draft and refine, brainstorm, ask questions, and use Claude as a sounding board. Cowork doesn't replace any of that. What it adds is the ability to hand Claude an entire piece of work (context-gathering, analysis, file production, tool use) and have it come back completed.

This is the single biggest shift for new Cowork users, so it's worth getting right. Coming from Chat, most people's first instinct is to type a question, see what comes back, type a follow-up, and iterate. That works in Cowork too, but you'll get the most out of it when you hand it the work you'd normally do yourself, not the work you'd normally ask about.

The differences go deeper than mindset. Mechanically, Chat is turn-by-turn. It can pull from your tools, but you stitch the steps together yourself. It is purpose-built for bounded exchanges and quick thinking. Cowork, on the other hand, sustains a whole piece of work: it pulls from many tools at once, runs through multi-step plans, and returns the finished output. That's a gap that uploading files to Chat can't fully close.
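
One way to see the mechanical difference is to ask who does the stitching. The sketch below is a loose analogy rather than a description of how either mode is built: pull_email, pull_calendar, summarize, delegate, the sample messages, and the output filename are all hypothetical stand-ins.

```python
import tempfile
from pathlib import Path
from typing import Callable


# Assumption: hypothetical stand-ins for connected tools, with made-up data.
def pull_email() -> list[str]:
    return ["Budget approved"]


def pull_calendar() -> list[str]:
    return ["Review on Friday"]


def summarize(items: list[str]) -> str:
    return "; ".join(items)


# Chat shape: each line is a separate turn, and you carry the results forward.
emails = pull_email()                        # turn 1
events = pull_calendar()                     # turn 2
chat_result = summarize(emails + events)     # turn 3; saving it is up to you


# Cowork shape: one hand-off gathers context, summarizes, and saves a file.
def delegate(sources: list[Callable[[], list[str]]], folder: Path) -> Path:
    context = [item for source in sources for item in source()]
    output = folder / "weekly_update.txt"    # hypothetical deliverable name
    output.write_text(summarize(context), encoding="utf-8")
    return output


# A temporary directory stands in for your working folder.
with tempfile.TemporaryDirectory() as tmp:
    deliverable = delegate([pull_email, pull_calendar], Path(tmp))
    cowork_result = deliverable.read_text(encoding="utf-8")

print(cowork_result)
```

Both paths arrive at the same text. The difference is that the first takes three turns from you and leaves the result in the conversation, while the second takes one request and ends in a saved file.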

You can see what makes a great Cowork task below.

[Interactive: what makes a great Cowork task]

How Cowork works in your environment

Cowork works in your environment, not adjacent to it.

  • On your files: Claude reads what's in the folder you point it at and writes finished outputs back to it.
  • In your apps: Claude pulls context from the email, calendar, messaging, drive, and CRM apps you've connected.
  • In your browser: for web tools that don't have a connector, Claude in Chrome reads and acts on the page itself, including dashboards, portals, or anything behind a login.
  • With your tools: Claude takes action instead of only describing what to do.
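
The list above implies a simple way of deciding where a given piece of work happens. Here is a minimal sketch of that idea, assuming a hypothetical working folder, a hypothetical set of connected apps, and a made-up helper called surface_for. It illustrates the reasoning, not Cowork's actual routing logic.

```python
from pathlib import PurePosixPath

# Assumptions: a hypothetical working folder and connector list.
WORKING_FOLDER = PurePosixPath("/work/q3-report")
CONNECTED_APPS = {"gmail", "calendar", "slack"}


def surface_for(kind: str, name: str) -> str:
    """Return where a resource would be reached (illustrative only)."""
    if kind == "file":
        # Lexical check (Python 3.9+); it does not resolve ".." or symlinks.
        inside = PurePosixPath(name).is_relative_to(WORKING_FOLDER)
        return "folder" if inside else "outside the working folder"
    if name in CONNECTED_APPS:
        return "connector"
    # A web tool with no connector falls back to the browser.
    return "browser"


print(surface_for("file", "/work/q3-report/notes.txt"))  # folder
print(surface_for("app", "slack"))                       # connector
print(surface_for("app", "vendor-portal"))               # browser
```

The ordering mirrors the lesson: the browser is the route for web tools that don't have a connector.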

Chat vs. Cowork vs. Code

Now that you know what Cowork is, take a moment to see how it fits alongside the other two ways to work with Claude in the desktop app: Chat and Claude Code.

The three modes are built for different shapes of work. Chat is turn-by-turn dialogue: quick exchanges, brainstorming, and exploratory thinking, one tool at a time. Cowork is what you've just been reading about: a workspace where Claude reaches across many tools, sustains work over time, and produces finished outputs. Code is a full development environment that runs inside your codebase, with terminal and git access, built for developers writing and shipping software.
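
Those distinctions can be boiled down to a rough rule of thumb. The sketch below is one possible reading of the paragraph above, not an official decision rule: the function pick_mode, its three inputs, and the "more than one tool" threshold are all assumptions made for illustration.

```python
# Assumption: a hypothetical heuristic; real tasks call for judgment.
def pick_mode(in_codebase: bool, tools_needed: int, ends_in_deliverable: bool) -> str:
    if in_codebase:
        # Writing and shipping software, with terminal and git access.
        return "Code"
    if tools_needed > 1 or ends_in_deliverable:
        # Spans several tools or ends in a finished output.
        return "Cowork"
    # Quick exchanges and exploratory thinking, one tool at a time.
    return "Chat"


# Hypothetical scenarios.
print(pick_mode(False, 0, False))  # brainstorm project names -> Chat
print(pick_mode(False, 3, True))   # weekly report from email, Slack, Drive -> Cowork
print(pick_mode(True, 1, True))    # fix a bug and commit it -> Code
```

The codebase question comes first because software work also ends in a deliverable, and checking it later would send those tasks to Cowork.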

The interactive below has two parts: a three-way comparison so you can see all three at a glance, and a six-task challenge that asks you to pick the right mode for each scenario.

[Interactive: three-way comparison and six-task challenge]

To recap: Chat is for thinking with Claude. Cowork is for delegating to Claude. Code is for building software with Claude. Most knowledge workers will live in Chat and Cowork, and use them for very different things.

Lesson reflection

Think about a task you did recently where the value was in the doing, not just the thinking. Maybe it spanned multiple tools. Maybe it ended in a deliverable you assembled by hand. Maybe it's something you do every week that you'd love to hand off to AI.

Hold on to that task. You can come back to it in Lesson 3, when you start identifying your own Cowork use cases, and again in Lesson 4, when you delegate your first real task.

What’s next

In the next lesson, you'll get Cowork set up: install the desktop app, point Claude at a working folder, add your first connectors, and learn the permissions model that keeps you in control of what Cowork can do.